# Grafana HTTP API — Endpoint Reference

All requests go to `${GRAFANA_URL}` with:

```
Authorization: Bearer ${GRAFANA_TOKEN}
Content-Type: application/json     # on any request with a body
```
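
A minimal sketch of applying these headers with the Python standard library. The helper names
`build_request` and `call` and the 30-second timeout are hypothetical choices, not part of Grafana.

```python
import json
import os
import urllib.request


def build_request(base_url, token, method, path, body=None):
    """Hypothetical helper: prepare an authenticated request without sending it."""
    headers = {"Authorization": f"Bearer {token}"}
    data = None
    if body is not None:
        # Content-Type is only needed when a body is present.
        headers["Content-Type"] = "application/json"
        data = json.dumps(body).encode("utf-8")
    url = base_url.rstrip("/") + path
    return urllib.request.Request(url, data=data, headers=headers, method=method)


def call(method, path, body=None):
    """Hypothetical helper: send the request and return the parsed JSON response."""
    req = build_request(
        os.environ["GRAFANA_URL"], os.environ["GRAFANA_TOKEN"], method, path, body
    )
    # urlopen raises urllib.error.HTTPError on 4xx/5xx; 30 s is an assumed timeout.
    with urllib.request.urlopen(req, timeout=30) as resp:
        raw = resp.read()
    return json.loads(raw) if raw else None
```

With both variables exported, `call("GET", "/api/user")` is a quick way to confirm the URL is right and the workspace is wired up.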

Official docs: `https://grafana.com/docs/grafana/latest/developer-resources/api-reference/http-api/`
(legacy `/api/` routes are catalogued under `.../http-api/api-legacy/`).

Grafana's API has grown organically, so paths aren't consistently versioned. Most live under
`/api/`. Starting with Grafana 13 these `/api/` routes are flagged as legacy in favor of
Kubernetes-style resource APIs under `/apis/<group>.grafana.app/...`, but the legacy routes are not
being disabled and remain fully operative — everything below works on current Grafana Cloud and
self-hosted instances. The unified-alerting provisioning endpoints are under
`/api/v1/provisioning/`. The Alertmanager-compatible endpoints are under
`/api/alertmanager/{am_name}/api/v2/`. The Prometheus-compatible read endpoints (for rule *state*)
are under `/api/prometheus/{am_name}/api/v1/`. `{am_name}` is `grafana` for the built-in
Alertmanager, or the datasource UID of an external one.

## Table of contents

- [Health & identity](#health--identity)
- [Search](#search)
- [Dashboards](#dashboards)
- [Folders](#folders)
- [Data sources](#data-sources)
- [Datasource queries (ds/query)](#datasource-queries-dsquery)
- [Alert rules (provisioning)](#alert-rules-provisioning)
- [Alert rule state](#alert-rule-state)
- [Contact points & notification policies](#contact-points--notification-policies)
- [Alertmanager: alerts, groups, silences](#alertmanager-alerts-groups-silences)
- [Annotations](#annotations)
- [Snapshots](#snapshots)
- [Orgs, users, teams, service accounts](#orgs-users-teams-service-accounts)
- [Short URLs](#short-urls)
- [Cross-cutting notes](#cross-cutting-notes)

---

## Health & identity

- **`GET /api/health`** — `{"database":"ok","version":"..."}`. No auth required.
- **`GET /api/user`** — Current authenticated user (or service account).
- **`GET /api/org`** — Current org for the token.
- **`GET /api/frontend/settings`** — Instance config (default datasource, feature toggles).

## Search

- **`GET /api/search`** — Params: `query`, `type` (`dash-db`/`dash-folder`), `tag` (repeatable), `folderUIDs` (repeatable), `starred`, `dashboardUIDs`, `limit` (≤5000), `page`, `sort` (`alpha-asc`/`alpha-desc`).
- **`GET /api/search/sorting`** — Available sort options.
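
A sketch of encoding the repeatable parameters and walking pages. `call(method, path)` is a
hypothetical transport that returns parsed JSON, the function names are illustrative, and stopping
on a short page assumes `limit` acts as the page size with `page` starting at 1.

```python
from urllib.parse import urlencode


def search_path(tags=(), folder_uids=(), limit=1000, page=1):
    """Hypothetical helper: build a dashboard search path."""
    params = {
        "type": "dash-db",
        "tag": list(tags),
        "folderUIDs": list(folder_uids),
        "limit": limit,
        "page": page,
    }
    # doseq=True repeats the key once per list item and drops empty lists.
    return "/api/search?" + urlencode(params, doseq=True)


def search_all(call, limit=1000, **filters):
    """Yield every hit. `call` is an assumed (method, path) -> JSON function."""
    page = 1
    while True:
        hits = call("GET", search_path(limit=limit, page=page, **filters))
        yield from hits
        if len(hits) < limit:  # assumption: a short page is the last page
            return
        page += 1
```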

## Dashboards

- **`GET /api/dashboards/uid/{uid}`** — Full dashboard JSON under `.dashboard`, plus `.meta` (folder, perms, version).
- **`POST /api/dashboards/db`** — Create or update. Body: `{"dashboard":{...},"folderUid":"...","overwrite":bool,"message":"..."}`. To update, put the existing `uid` and current `version` in `dashboard`. Returns `{"id","uid","url","status","version"}`. `412` on version conflict.
- **`DELETE /api/dashboards/uid/{uid}`** — Delete.
- **`GET /api/dashboards/uid/{uid}/versions`** — Version history. Params: `limit`, `start`.
- **`GET /api/dashboards/uid/{uid}/versions/{ver}`** — A specific version's full JSON.
- **`POST /api/dashboards/uid/{uid}/restore`** — Body: `{"version": N}`. (Not on the public Dashboard Versions docs page; present in Grafana source.)
- **`GET /api/dashboards/home`** — The org's home dashboard (returns `{"redirectUri": ...}` if one is set).
- **`GET /api/dashboards/tags`** — All tags with counts.
- **`GET/POST /api/dashboards/uid/{uid}/permissions`** — View/set folder- and dashboard-level ACLs.
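
Updating a dashboard safely is a read-modify-write loop around the `412` conflict. This sketch
assumes a hypothetical `call(method, path, body=None)` that returns parsed JSON and raises
`urllib.error.HTTPError` on failure, and that `.meta` exposes the folder as `folderUid`.

```python
import urllib.error


def update_dashboard(call, uid, edit, message, attempts=3):
    """Hypothetical helper: apply `edit` to the latest dashboard JSON and save it."""
    for attempt in range(attempts):
        current = call("GET", f"/api/dashboards/uid/{uid}")
        dashboard = current["dashboard"]  # already carries `uid` and `version`
        edit(dashboard)  # caller mutates the dict in place
        body = {
            "dashboard": dashboard,
            # Assumed field name; resending it keeps the dashboard in its folder.
            "folderUid": current["meta"].get("folderUid", ""),
            "overwrite": False,  # let the server reject a stale version
            "message": message,
        }
        try:
            return call("POST", "/api/dashboards/db", body)
        except urllib.error.HTTPError as err:
            # Retry only on 412, re-reading the newer version first.
            if err.code != 412 or attempt == attempts - 1:
                raise
```

Setting `overwrite` to `true` skips the version check and would silently discard a concurrent edit.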

## Folders

- **`GET /api/folders`** — List. Params: `limit` (default 1000, acts as page size), `page`, `parentUid` (nested folders).
- **`GET /api/folders/{uid}`** — One folder.
- **`POST /api/folders`** — Body: `{"uid":null,"title":"...","parentUid":"..."}`.
- **`PUT /api/folders/{uid}`** — Body: `{"title":"...","version":N,"overwrite":bool}`.
- **`DELETE /api/folders/{uid}`** — Delete the folder and the dashboards in it. Param: `forceDeleteRules=true` to also delete the alert rules inside.
- **`GET/POST /api/folders/{uid}/permissions`** — Folder ACL.
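
A sketch of renaming and deleting a folder. `call(method, path, body=None)` and the function names
are hypothetical, and it assumes the single-folder GET response includes a `version` field.

```python
def rename_folder(call, uid, title):
    """Hypothetical helper: rename a folder without clobbering a newer edit."""
    folder = call("GET", f"/api/folders/{uid}")
    # Assumption: the GET response carries the folder's current `version`.
    body = {"title": title, "version": folder["version"], "overwrite": False}
    return call("PUT", f"/api/folders/{uid}", body)


def delete_folder_path(uid, delete_rules=False):
    """Hypothetical helper: opt in explicitly before removing alert rules."""
    path = f"/api/folders/{uid}"
    return path + "?forceDeleteRules=true" if delete_rules else path
```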

## Data sources

- **`GET /api/datasources`** — List all (needs datasource read permission). Each has `uid`, `name`, `type`, `url`, `isDefault`.
- **`GET /api/datasources/uid/{uid}`** — One datasource.
- **`GET /api/datasources/name/{name}`** — Look up by name (URL-encode it). Deprecated; prefer the `uid/` path.
- **`POST /api/datasources`** — Create. The body varies by `type`; include `type`, `name`, `url`, `access` (`proxy`/`direct`), `jsonData`, `secureJsonData`.
- **`PUT/DELETE /api/datasources/uid/{uid}`** — Update / delete.
- **`GET /api/datasources/uid/{uid}/health`** — Test the connection.
- **`GET/POST /api/datasources/uid/{uid}/resources/{path}`** — Proxied calls to the datasource's own API. For Prometheus: `.../resources/api/v1/metadata`, `.../resources/api/v1/label/__name__/values`, `.../resources/api/v1/series`.
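
A sketch of building the name lookup and `resources/` paths. The helper names and
`call(method, path)` are hypothetical, and it assumes the Prometheus response envelope
(`{"status": ..., "data": ...}`) is passed through unchanged.

```python
from urllib.parse import quote, urlencode


def by_name_path(name):
    """Hypothetical helper: safe="" also escapes "/" inside the name."""
    return "/api/datasources/name/" + quote(name, safe="")


def resource_path(uid, path, params=None):
    """Hypothetical helper: path for a proxied call to the datasource's API."""
    base = f"/api/datasources/uid/{uid}/resources/{path}"
    return f"{base}?{urlencode(params)}" if params else base


def metric_names(call, uid):
    """List metric names, assuming the list sits under the `data` key."""
    response = call("GET", resource_path(uid, "api/v1/label/__name__/values"))
    return response["data"]
```

For series lookups, Prometheus takes a `match[]` selector:
`resource_path(uid, "api/v1/series", {"match[]": "up"})`.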

## Datasource queries (ds/query)

`POST /api/ds/query` with body:

```json
{
  "from": "1700000000000",         // ms epoch, string or int. Relative like "now-1h" also works.
  "to": "now",
  "queries": [
    { "refId": "A", "datasource": {"uid": "<uid>"}, "intervalMs": 30000, "maxDataPoints": 500,
      ... per-datasource fields ... }
  ]
}
```

Multiple `queries[]` with different `refId`s run in one call. Per-datasource shapes:

- **`prometheus`** — `expr` (PromQL). `instant: true` for a point-in-time query, `range: true` for a range query.
- **`loki`** — `expr` (LogQL). `queryType`: `range` or `instant`. `maxLines`.
- **`influxdb`** — `query` (InfluxQL) or `rawQuery`. Flux uses `query` with `queryType: "flux"`.
- **`elasticsearch`** — `query` (Lucene), `bucketAggs`, `metrics`, `timeField`.
- **`postgres` / `mysql` / `mssql`** — `rawSql`, `format`: `table` or `time_series`.
- **`cloudwatch`** — `namespace`, `metricName`, `dimensions`, `statistic`, `region`, `queryMode`.
- **`graphite`** — `target`.
- **`tempo`** — `query` (TraceQL), `queryType`.
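
A sketch of one call that queries Prometheus and Loki together. The function name, the two
expressions, and the `maxLines` value are illustrative assumptions; the field names come from the
shapes listed above.

```python
def ds_query_body(prom_uid, loki_uid, start="now-1h", end="now"):
    """Hypothetical helper: body for POST /api/ds/query with two queries."""
    common = {"intervalMs": 30000, "maxDataPoints": 500}
    return {
        # str() sends ms epochs as strings and leaves relative times untouched.
        "from": str(start),
        "to": str(end),
        "queries": [
            {
                "refId": "A",
                "datasource": {"uid": prom_uid},
                **common,
                "expr": "up",  # example PromQL
                "range": True,
            },
            {
                "refId": "B",  # must differ from A; results are keyed by refId
                "datasource": {"uid": loki_uid},
                **common,
                "expr": '{job="api"} |= "error"',  # example LogQL, assumed label
                "queryType": "range",
                "maxLines": 100,
            },
        ],
    }
```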

Responses are Grafana data frames:
`{"results": {"<refId>": {"frames": [{"schema": {...}, "data": {"values": [[...], [...]]}}]}}}`. On
error, `results.<refId>.error` and `results.<refId>.errorSource` are set and `frames` is empty.
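
Frames are columnar: each inner list of `values` is one field, not one row. A sketch of pivoting
them into rows, assuming `schema.fields[].name` lists the columns in the same order as `values`;
`frame_rows` is a hypothetical name.

```python
def frame_rows(response, ref_id):
    """Hypothetical helper: flatten all frames for one refId into row dicts."""
    result = response["results"][ref_id]
    if result.get("error"):
        source = result.get("errorSource", "unknown")
        raise RuntimeError(f"query {ref_id} failed ({source}): {result['error']}")
    rows = []
    for frame in result.get("frames", []):
        # Assumption: field order matches the column order in data.values.
        names = [field["name"] for field in frame["schema"]["fields"]]
        # zip(*columns) transposes columns into rows.
        for values in zip(*frame["data"]["values"]):
            rows.append(dict(zip(names, values)))
    return rows
```

Check `error` per `refId`, since one query in a multi-query call can fail independently.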

## Alert rules (provisioning)

Full CRUD on Grafana-managed alert rule **definitions**. Does not include live state.

- **`GET /api/v1/provisioning/alert-rules`** — All rules.
- **`GET /api/v1/provisioning/alert-rules/{uid}`** — One rule.
- **`POST /api/v1/provisioning/alert-rules`** — Create. Body: `{"title","folderUID","ruleGroup","condition","data":[{"refId","relativeTimeRange","datasourceUid","model":{...}}],"noDataState","execErrState","for","keepFiringFor","labels","annotations"}`. Header `X-Disable-Provenance: true` to allow UI edits afterward.
- **`PUT/DELETE /api/v1/provisioning/alert-rules/{uid}`** — Update / delete.
- **`GET/PUT /api/v1/provisioning/folder/{folderUid}/rule-groups/{group}`** — Whole rule group (shared interval).
- **`GET /api/v1/provisioning/alert-rules/export`** — YAML/HCL export. Param: `format=yaml`.
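
A sketch of a create payload in which query `A` feeds expression `B`, and `condition` points at
`B`. The `__expr__` datasource UID, the `math` expression model, `relativeTimeRange` in seconds, and
the state and duration values are assumptions; compare them with an exported rule from your
instance. `rule_request` is a hypothetical name.

```python
def rule_request(title, folder_uid, group, prom_uid, expr, threshold):
    """Hypothetical helper: extra headers and body for creating an alert rule."""
    headers = {"X-Disable-Provenance": "true"}  # keep the rule editable in the UI
    body = {
        "title": title,
        "folderUID": folder_uid,
        "ruleGroup": group,
        "condition": "B",  # refId whose result decides whether the rule fires
        "data": [
            {
                "refId": "A",
                # Assumption: seconds before now (last 10 minutes).
                "relativeTimeRange": {"from": 600, "to": 0},
                "datasourceUid": prom_uid,
                "model": {"refId": "A", "expr": expr, "instant": True},
            },
            {
                "refId": "B",
                "relativeTimeRange": {"from": 0, "to": 0},
                "datasourceUid": "__expr__",  # assumed server-side expression UID
                "model": {
                    "refId": "B",
                    "type": "math",
                    "expression": f"$A > {threshold}",
                },
            },
        ],
        "noDataState": "NoData",  # assumed value
        "execErrState": "Error",  # assumed value
        "for": "5m",
        "labels": {"severity": "warning"},  # example label
        "annotations": {"summary": title},
    }
    return headers, body
```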

## Alert rule state

Read-only, Prometheus-compatible. This is where you find **what's firing right now**.

- **`GET /api/prometheus/grafana/api/v1/rules`** — All groups → rules with `state` (`firing`/`pending`/`inactive`), `health`, `lastEvaluation`, per-instance `alerts[]`. Params: `dashboard_uid`, `panel_id`, `rule_name`, `state` (repeatable).
- **`GET /api/prometheus/grafana/api/v1/alerts`** — Flat list of active alert instances.
- **`GET /api/v1/rules/history`** — State-change history. Params: `from`, `to` (unix s), `ruleUID`, `labels_<name>`.

Replace `grafana` with a datasource UID to read an **external** Alertmanager/Prometheus.
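
A sketch of listing what is firing. `call(method, path)` and `firing_rules` are hypothetical, and it
assumes the Prometheus-style envelope `data.groups[].rules[]` with a `name` on groups and rules.

```python
def firing_rules(call, source="grafana"):
    """Hypothetical helper: (group, rule, instance count) for each firing rule."""
    response = call("GET", f"/api/prometheus/{source}/api/v1/rules?state=firing")
    firing = []
    # Assumption: groups are nested under data.groups.
    for group in response["data"]["groups"]:
        for rule in group["rules"]:
            # Re-check locally in case the source ignores the `state` param.
            if rule.get("state") == "firing":
                firing.append((group["name"], rule["name"], len(rule.get("alerts") or [])))
    return firing
```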

## Contact points & notification policies

- **`GET/POST /api/v1/provisioning/contact-points`** — List / create. Each has `uid`, `name`, `type` (`slack`/`email`/`pagerduty`/`webhook`/...), `settings`.
- **`PUT/DELETE /api/v1/provisioning/contact-points/{uid}`** — Update / delete.
- **`GET/PUT /api/v1/provisioning/policies`** — The notification routing tree. PUT replaces the whole tree, so GET it first and send back the modified copy.
- **`GET/POST /api/v1/provisioning/mute-timings`** — Time windows where notifications are suppressed.
- **`GET /api/v1/provisioning/templates`** — List notification message templates.
- **`PUT /api/v1/provisioning/templates/{name}`** — Create / update one template.
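
Because the policy PUT replaces everything, adding one route means editing the fetched tree. This
sketch assumes the tree uses `routes`, `receiver`, and `object_matchers` keys;
`call(method, path, body=None)` and `add_route` are hypothetical.

```python
def add_route(call, receiver, label, value):
    """Hypothetical helper: append a child route and keep the existing ones."""
    path = "/api/v1/provisioning/policies"
    tree = call("GET", path)
    route = {
        "receiver": receiver,  # assumed to be a contact point `name`
        "object_matchers": [[label, "=", value]],  # assumed [label, op, value] form
    }
    # `routes` may be missing or null when only the default policy exists.
    tree["routes"] = (tree.get("routes") or []) + [route]
    return call("PUT", path, tree)
```

An edit made by someone else between the GET and the PUT would be overwritten, so keep the window
short.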

## Alertmanager: alerts, groups, silences

`{am}` is `grafana` or an external Alertmanager datasource UID.

- **`GET /api/alertmanager/{am}/api/v2/alerts`** — Active alerts. Params: `filter` (matcher, e.g. `alertname="X"`), `silenced`, `inhibited`, `active`.
- **`GET /api/alertmanager/{am}/api/v2/alerts/groups`** — Alerts grouped per notification policy.
- **`GET/POST /api/alertmanager/{am}/api/v2/silences`** — List / create. Body: `{"matchers":[{"name","value","isRegex","isEqual"}],"startsAt","endsAt","createdBy","comment"}`. Timestamps are RFC-3339.
- **`GET/DELETE /api/alertmanager/{am}/api/v2/silence/{id}`** — Fetch / expire a silence.
- **`GET /api/alertmanager/{am}/api/v2/status`** — Alertmanager config + version.
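
A sketch of a silence body that mutes one alert by exact name. `silence_body` and its parameters are
hypothetical; the field names come from the silence body above.

```python
from datetime import datetime, timedelta, timezone

RFC3339_UTC = "%Y-%m-%dT%H:%M:%SZ"


def silence_body(alertname, hours, created_by, comment, now=None):
    """Hypothetical helper: body for POST /api/alertmanager/{am}/api/v2/silences."""
    # Convert to UTC so the literal "Z" suffix in the format is accurate.
    start = (now or datetime.now(timezone.utc)).astimezone(timezone.utc)
    return {
        "matchers": [
            # isRegex=False with isEqual=True means alertname="<value>".
            {"name": "alertname", "value": alertname, "isRegex": False, "isEqual": True}
        ],
        "startsAt": start.strftime(RFC3339_UTC),
        "endsAt": (start + timedelta(hours=hours)).strftime(RFC3339_UTC),
        "createdBy": created_by,
        "comment": comment,
    }
```

Note the path difference: list and create use `silences`, while fetch and expire use `silence/{id}`.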

## Annotations

- **`GET /api/annotations`** — Params: `from`, `to` (ms epoch), `tags` (repeatable, AND), `type` (`annotation`/`alert`), `dashboardUID`, `panelId`, `limit` (default 100, no `page`).
- **`POST /api/annotations`** — Body: `{"time":<ms>,"timeEnd":<ms opt.>,"tags":[],"text":"...","dashboardUID":"...","panelId":N}`. Omit dashboard for a global annotation.
- **`POST /api/annotations/graphite`** — Graphite-format shim: `{"what","tags","when","data"}`.
- **`GET/PUT/PATCH/DELETE /api/annotations/{id}`** — CRUD on one.
- **`GET /api/annotations/tags`** — Tag suggestions with counts.
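
A sketch of building a create body that covers point, region, global, and panel-scoped annotations.
`annotation_body` and its parameters are hypothetical, and inputs are assumed to be unix seconds.

```python
def annotation_body(text, tags, start_s, end_s=None, dashboard_uid=None, panel_id=None):
    """Hypothetical helper: body for POST /api/annotations."""
    # The endpoint expects ms epoch, so convert from the assumed unix seconds.
    body = {"time": int(start_s * 1000), "tags": list(tags), "text": text}
    if end_s is not None:
        body["timeEnd"] = int(end_s * 1000)  # adds an end time to mark a range
    if dashboard_uid is not None:
        body["dashboardUID"] = dashboard_uid  # left out for a global annotation
        if panel_id is not None:
            body["panelId"] = panel_id
    return body
```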

## Snapshots

- **`GET /api/dashboard/snapshots`** — List.
- **`POST /api/snapshots`** — Create from a dashboard JSON. Body: `{"dashboard":{...},"expires":<s>,"external":bool}`. Returns a share key.
- **`GET/DELETE /api/snapshots/{key}`** — Fetch / delete.

## Orgs, users, teams, service accounts

- **`GET /api/org`** — Current org.
- **`GET /api/org/users`** — Members of current org.
- **`GET /api/users/lookup?loginOrEmail=...`** — Resolve a user.
- **`GET /api/teams/search?query=...`** — Search teams.
- **`GET /api/teams/{id}/members`** — Team membership.
- **`GET /api/serviceaccounts/search`** — List service accounts.
- **`GET/POST /api/serviceaccounts/{id}/tokens`** — List / create tokens for a service account.
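
Token endpoints take a numeric `id`, so a name has to be resolved first. This sketch assumes the
search accepts `query` and returns `serviceAccounts[]`, and that token creation takes `name` and
`secondsToLive` and returns the secret as `key`; `call` and `create_token` are hypothetical.

```python
from urllib.parse import urlencode


def create_token(call, account_name, token_name, ttl_seconds=86400):
    """Hypothetical helper: create a token for a service account found by name."""
    found = call("GET", "/api/serviceaccounts/search?" + urlencode({"query": account_name}))
    # Assumed response key; filter to an exact match in case search is fuzzy.
    matches = [sa for sa in found["serviceAccounts"] if sa["name"] == account_name]
    if len(matches) != 1:
        raise LookupError(f"expected one account named {account_name!r}, got {len(matches)}")
    body = {"name": token_name, "secondsToLive": ttl_seconds}  # assumed field names
    created = call("POST", f"/api/serviceaccounts/{matches[0]['id']}/tokens", body)
    return created["key"]  # assumed field holding the secret
```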

## Short URLs

- **`POST /api/short-urls`** — Body: `{"path": "d/abc/my-dash?from=...&to=..."}` (path only, no host). Returns `{"uid","url"}`. Useful for sharing a dashboard with a specific time range pinned.
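
A sketch of pinning an absolute range. `short_url_body` is a hypothetical name, and it assumes
dashboard URLs accept ms epoch values for `from` and `to`.

```python
from urllib.parse import urlencode


def short_url_body(uid, slug, from_ms, to_ms):
    """Hypothetical helper: body for POST /api/short-urls."""
    # Absolute ms epochs (assumed unit) stay fixed; "now-1h" would shift on each visit.
    query = urlencode({"from": from_ms, "to": to_ms})
    # Relative path only: no scheme, no host, no leading slash.
    return {"path": f"d/{uid}/{slug}?{query}"}
```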

---

## Cross-cutting notes

**Time units** are not uniform; see the top of `../SKILL.md`. Each endpoint above that takes a
timestamp notes its unit inline (ms epoch, unix s, RFC-3339).
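
A sketch of deriving all three forms from one timezone-aware `datetime`; `time_forms` and its keys
are hypothetical names.

```python
from datetime import datetime, timezone


def time_forms(moment):
    """Hypothetical helper: one instant in each unit the API uses."""
    if moment.tzinfo is None:
        # A naive datetime would be interpreted as local time.
        raise ValueError("pass a timezone-aware datetime")
    utc = moment.astimezone(timezone.utc)
    return {
        "ms_epoch": int(utc.timestamp() * 1000),  # annotations, ds/query
        "unix_s": int(utc.timestamp()),  # rule state history
        "rfc3339": utc.strftime("%Y-%m-%dT%H:%M:%SZ"),  # silences
    }


now_forms = time_forms(datetime.now(timezone.utc))
```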

**UIDs vs IDs.** Newer endpoints use string UIDs; older ones use numeric IDs. Prefer UIDs: they
survive dashboard export/import across instances, while numeric IDs don't. Where both exist, use
the UID route: the `uid/` path for dashboards and datasources, and `/api/folders/{uid}` for folders.

**Provenance.** Resources created via the provisioning API are flagged as provisioned and the UI
refuses to edit them. Send the header `X-Disable-Provenance: true` on provisioning POST/PUT if
humans should be able to edit the result in the UI.

**Permissions.** Service account roles: `Viewer` (read dashboards + run datasource queries),
`Editor` (create/edit dashboards, annotations, silences), `Admin` (users, datasources, service
accounts). Folder-level permissions can grant more or less than the org role on specific folders.
